# Sentry triage × Claude Managed Agents

Scheduled deployment: cron → Managed Agents session → Sentry MCP search and
optional Seer root cause analysis (RCA) → `/mnt/session/outputs/TRIAGE_REPORT.md`.
Sentry auth is a refreshable `mcp_oauth` vault credential; the sandbox never
holds a token.
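
A toy model of that trust boundary, assuming the header is attached outside the sandbox and an expired access token is refreshed first. `VaultCredential`, `authorize`, the request shape, and the token values are hypothetical; this is not the platform's code.

```python
from dataclasses import dataclass
from typing import Callable


@dataclass
class VaultCredential:
    """Hypothetical stand-in for an `mcp_oauth` vault credential."""
    access_token: str
    refresh_token: str
    expires_at: float


def authorize(
    request: dict,
    cred: VaultCredential,
    refresh: Callable[[str], tuple[str, float]],
    now: float,
) -> dict:
    """Hypothetical vault-side step; assumed to run outside the sandbox."""
    if now >= cred.expires_at:
        # Trade the refresh token for a new access token and expiry.
        cred.access_token, cred.expires_at = refresh(cred.refresh_token)
    headers = {**request.get("headers", {}), "Authorization": f"Bearer {cred.access_token}"}
    # Return a copy so the sandbox's request object never gains the token.
    return {**request, "headers": headers}


sandbox_request = {"url": "https://mcp.sentry.dev/mcp", "headers": {}}
cred = VaultCredential("old-token", "refresh-token", expires_at=100.0)
outbound = authorize(sandbox_request, cred, lambda _: ("new-token", 200.0), now=150.0)
print(outbound["headers"]["Authorization"])  # Bearer new-token
```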

## When the user asks to set this up, get it working, or debug it

1. **Invoke `/claude-api` first.** That skill loads the full Managed Agents API reference (agents, sessions, environments, events, webhooks, deployments, vaults, memory stores). Use it as the source of truth for any SDK call or resource file you edit. Don't guess field names.
2. **Read `./skill.md`** and walk the user through its checklist in order. It covers the gotchas (the vault always sends `Authorization: Bearer`, `allow_mcp_servers` vs `allowed_hosts`, archive-to-reauthorize, a deployment pins an agent version, DST cron semantics, auto-pause) and includes the debugging table.
3. **Use the installed Sentry plugin** to list the organizations and projects the user can access, and ask them to pick the target. Never guess. If the plugin's `sentry` MCP server is not authenticated, ask the user to run `/mcp` and sign in.
4. **Explain the two OAuth grants** before the second browser window opens: Claude Code's plugin credential serves this conversation; the grant `oauth_setup.py` saves to the vault serves unattended runs. Never inspect or copy Claude Code's credential storage, and never put a Sentry token in `.env`, a shell variable, or the agent prompt.
5. **Run the flow**: `uv sync`, then `./agents/setup.sh --org <slug> --project <slug>`, then `uv run python deploy.py`, then `uv run python run_now.py`. During setup, wait while the user approves in the browser, and tell them to leave only **Inspect Issues & Events** and **Seer** checked on Sentry's screen. Read the `credential: validation status` line from setup and any `session.error` from the run, then inspect the downloaded report.
6. **Recognize the SSO limitation.** If validation says `invalid`, or the first run fails with `mcp_authentication_failed_error` or shows 403s inside tool results, the organization is rejecting the user-bound MCP OAuth token (SSO enforcement or a similar policy; this is not specific to any one org). The org-issued token that would work needs `Authorization: Sentry-Bearer`, but the vault can only send `Bearer`, so re-authorizing will not help. Do not loop on it. Show the user the README's "Known limitations" section and the `sentry-cli` alternative it points to.
7. **Do not leave the schedule active without asking.** For a disposable evaluation, `uv run python teardown.py` removes everything.
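
The three signals in step 6 can be sketched as one check. The function name and its arguments are hypothetical; `validation_status` is the status read from setup's `credential: validation status` line.

```python
import re


def org_rejects_user_token(
    validation_status: str, error_types: list[str], tool_results: list[str]
) -> bool:
    """Hypothetical helper: True means stop re-authorizing and show the README."""
    if validation_status == "invalid":
        return True
    if "mcp_authentication_failed_error" in error_types:
        return True
    # Word boundaries keep longer numbers such as 14030 from matching.
    return any(re.search(r"\b403\b", text) for text in tool_results)


print(org_rejects_user_token("invalid", [], []))  # True
```

The status is compared as a whole word because `invalid` contains `valid`. The 403 match is only a heuristic: a successful tool result can quote a 403 from the monitored app, so read the result before concluding.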

Provisioning is `./agents/setup.sh` (requires `ant` 2.0 or later, `jq`, and `uv`). It records the slugs in the ignored `sentry-config.json`, then runs `ant apply --yes agents environments vaults`, which creates the agent, environment, and vault and records their IDs in `claude-lock.json`. If the vault has no credential for `https://mcp.sentry.dev/mcp`, it then runs `oauth_setup.py`. Re-runs publish file edits as a new agent version and re-pin the deployment through `deploy.py`. If `ant apply` prints `refusing to apply`, show the user the reason before reaching for `--force`.
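
A minimal sketch of the decisions that follow `ant apply`, not a port of `setup.sh`. `steps_after_apply` and its arguments are hypothetical.

```python
SENTRY_MCP_URL = "https://mcp.sentry.dev/mcp"


def steps_after_apply(
    apply_output: str, credential_urls: list[str], is_rerun: bool
) -> list[str]:
    """Hypothetical planner: returns the scripts to run next, in order."""
    if "refusing to apply" in apply_output:
        # Surface the reason instead of retrying with --force.
        raise RuntimeError(apply_output.strip())
    steps = []
    if SENTRY_MCP_URL not in {url.rstrip("/") for url in credential_urls}:
        steps.append("oauth_setup.py")
    if is_rerun:
        # Re-runs re-pin the deployment through deploy.py.
        steps.append("deploy.py")
    return steps


first_run = steps_after_apply("", [], is_rerun=False)
re_run = steps_after_apply("", [SENTRY_MCP_URL], is_rerun=True)
print(first_run)  # ['oauth_setup.py']
print(re_run)  # ['deploy.py']
```

Keying the OAuth step on the credential's presence means a re-run does not open the browser again.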

The agent uses `mcp_servers` plus a fail-closed `mcp_toolset` with four tools enabled (`search_issues`, `search_events`, `get_sentry_resource`, `analyze_issue_with_seer`). A new resource is one more file (`memory_stores/<name>.yaml`, another `vaults/<name>.yaml`) added to the `ant apply` line in `setup.sh`. Its ID lands in `claude-lock.json`; read it with `lockfile_id()` the way `deploy.py` does.
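
A minimal sketch of what fail-closed means here: tools default to disabled and only the four named ones are switched on. `exposed_tools` and `some_new_tool` are hypothetical, and the block models the behavior only; take the real `mcp_toolset` field names from `/claude-api`.

```python
# The four tools named above; everything else falls back to the default.
OVERRIDES = {
    "search_issues": True,
    "search_events": True,
    "get_sentry_resource": True,
    "analyze_issue_with_seer": True,
}


def exposed_tools(server_tools: list[str], default_enabled: bool = False) -> list[str]:
    """Hypothetical helper: the server tools the agent would be allowed to call."""
    return [name for name in server_tools if OVERRIDES.get(name, default_enabled)]


# `some_new_tool` is a hypothetical tool the server starts advertising later.
advertised = ["search_issues", "some_new_tool", "search_events"]
print(exposed_tools(advertised))  # ['search_issues', 'search_events']
```

With the default off, a tool the server adds later stays unavailable to unattended runs until someone enables it by name.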
