# Sentry triage × Claude Managed Agents

A scheduled [Managed Agent](https://platform.claude.com/docs/en/managed-agents/overview)
that uses Sentry's hosted MCP server to rank the last 24 hours of issues and,
when available, ask Seer for root-cause analysis and remediation guidance. It
writes a one-page `TRIAGE_REPORT.md`. No host process stays running: the cron
schedule and the refreshable Sentry OAuth credential both live on Anthropic's
platform.

```
cron (0 9 * * 1-5) ──▶ deployment ──▶ Managed Agents session
                                         │  Sentry MCP tools:
                                         │  search + issue context
                                         │  + Seer RCA when available
                                         ▼
                        vault: mcp_oauth credential injected
                        on the connection to mcp.sentry.dev
                                         ▼
                        TRIAGE_REPORT.md in /mnt/session/outputs/
```

The Sentry credential is an `mcp_oauth` vault credential keyed to
`https://mcp.sentry.dev/mcp`. Anthropic attaches it to the agent's connection
to that server and refreshes it with the stored refresh token. The sandbox
never holds a token, and the model never sees one.

## Quickstart

You need:

- [Claude Code](https://docs.claude.com/en/docs/claude-code)
- [uv](https://docs.astral.sh/uv/)
- the [`ant` CLI](https://platform.claude.com/docs/en/cli-sdks-libraries/cli/quickstart)
  2.0 or later (`brew install anthropics/tap/ant`) and `jq`
- Anthropic auth: `ant auth login` once, or `ANTHROPIC_API_KEY` in `.env`
- a Sentry account with access to the organization and project to triage

```bash
cd managed-agents/sentry
./start.sh
```

`start.sh` installs or updates [Sentry's Agent Plugin for Claude
Code](https://docs.sentry.io/ai/agent-plugin/) at project scope
(`.claude/settings.json` records it), then starts Claude with this repository's
walkthrough. The plugin gives the setup conversation an authenticated Sentry MCP
connection, so Claude can list your organizations and projects and confirm the
target with you instead of guessing. If Claude reports the plugin's `sentry`
server as unauthenticated, run `/mcp` inside Claude Code and sign in; that is
the first of two browser authorizations.

The second authorization opens during `./agents/setup.sh`, and it is expected:
Claude Code owns the plugin's OAuth session and does not share it, so scheduled
Managed Agents sessions need their own credential in an Anthropic vault.
`oauth_setup.py` obtains that grant with PKCE and writes the access and refresh
tokens straight to the vault. No Sentry token goes into `.env`, a command-line
argument, or the agent prompt. On Sentry's approval screen, leave only
**Inspect Issues & Events** and **Seer** checked; untick **Triage Issues** and
**Manage Projects & Teams**. The agent independently allowlists only four MCP
tools (`search_issues`, `search_events`, `get_sentry_resource`,
`analyze_issue_with_seer`), so the grant and the tool list are both read-only.
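
PKCE ties the authorization code to the process that started the flow. The
sketch below shows only the verifier and challenge generation defined in
RFC 7636. It shows the RFC's `S256` method, and the function names are
hypothetical rather than taken from `oauth_setup.py`.

```python
import base64
import hashlib
import secrets


def b64url(raw: bytes) -> str:
    """Encode as base64url without padding, as RFC 7636 requires."""
    return base64.urlsafe_b64encode(raw).rstrip(b"=").decode("ascii")


def new_verifier() -> str:
    """Return a random verifier: 32 bytes encode to 43 characters, the minimum length."""
    return b64url(secrets.token_bytes(32))


def s256_challenge(verifier: str) -> str:
    """Hash the verifier with SHA-256, as the S256 method defines."""
    return b64url(hashlib.sha256(verifier.encode("ascii")).digest())


verifier = new_verifier()             # kept locally, sent only to the token endpoint
challenge = s256_challenge(verifier)  # sent in the browser authorization URL
```

The browser sees only the challenge, so an intercepted authorization code
cannot be exchanged for tokens without the verifier.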

The walkthrough provisions the resources, creates the schedule, triggers one
run, downloads the report, and asks whether to leave the schedule active.

## By hand

The same steps, without Claude Code:

```bash
ant auth login                                     # or put ANTHROPIC_API_KEY in .env
uv sync
./agents/setup.sh --org <org-slug> --project <project-slug>   # omit the flags to be prompted
uv run python deploy.py                            # schedules it: weekday mornings, 9 AM Eastern
uv run python run_now.py                           # manual run: streams the session, downloads TRIAGE_REPORT.md to reports/<session_id>/
```

`setup.sh` records the two non-secret slugs in the git-ignored
`sentry-config.json`, then runs
[`ant apply`](https://platform.claude.com/docs/en/cli-sdks-libraries/cli/apply)
on three files:

- the agent in [`agents/sentry-triage.md`](agents/sentry-triage.md), whose
  frontmatter is the configuration and whose prose is the system prompt
- the environment in [`environments/sentry-triage.yaml`](environments/sentry-triage.yaml)
- the vault in [`vaults/sentry-triage.yaml`](vaults/sentry-triage.yaml)

`ant apply` creates the three resources and records their IDs in
`claude-lock.json`, which `deploy.py` reads. It never handles secrets, so `setup.sh`
then runs `oauth_setup.py`, which opens the browser authorization, creates the
credential with `ant beta:vaults:credentials create`, and probes it with
`ant beta:vaults:credentials mcp-oauth-validate`. Re-running `setup.sh` reuses
the credential, publishes any file edits as a new agent version, and re-pins
the deployment to it. This repository ignores `claude-lock.json`, since every
reader creates their own resources. In a project of your own, commit it.
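
The schedule is the five-field cron expression `0 9 * * 1-5`: minute 0, hour 9,
Monday through Friday. To predict when the next run should fire, a minimal
sketch follows. It assumes naive datetimes in Eastern wall-clock time, and
`next_run` is a hypothetical helper, not part of this repository or the
platform's scheduler.

```python
from datetime import datetime, timedelta


def next_run(after: datetime) -> datetime:
    """Hypothetical helper: first match of `0 9 * * 1-5` strictly after `after`."""
    # Assumption: `after` is wall-clock time in the schedule's zone (Eastern).
    candidate = after.replace(hour=9, minute=0, second=0, microsecond=0)
    if candidate <= after:
        candidate += timedelta(days=1)  # today's slot has already passed
    # Cron days 1-5 line up with isoweekday(): Monday is 1, Friday is 5.
    while candidate.isoweekday() > 5:
        candidate += timedelta(days=1)
    return candidate


# Friday 10:00 rolls over the weekend to Monday 09:00.
print(next_run(datetime(2025, 1, 3, 10, 0)))  # 2025-01-06 09:00:00
```

If the 24-hour window is applied literally, Monday's run starts from Sunday
9 AM, so events between Friday 9 AM and Sunday 9 AM fall outside every run's
window.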

## What a run does

1. Search the selected project for unresolved issues seen in the last 24 hours.
2. Pull representative events, stack traces, and release and trace context for
   the highest-impact candidates.
3. Classify each issue as new, regression, escalating, or ongoing, and rank the
   issues by users affected.
4. Call `analyze_issue_with_seer` for the top issues. If Seer is unavailable
   for the organization, stop retrying and continue with clearly labeled model
   hypotheses.
5. Write a one-page report with explicit Seer availability, evidence, root
   cause, and remediation guidance.
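
The model carries out these steps from its system prompt, not from code, but
steps 3 and 4 can be sketched as control flow. The cutoff of five top issues
comes from that prompt. The `Issue` fields and `SeerUnavailable` are
hypothetical; `ask_seer` stands in for the `analyze_issue_with_seer` tool call.

```python
from dataclasses import dataclass
from typing import Callable


class SeerUnavailable(Exception):
    """Hypothetical signal that Seer is not available for the organization."""


@dataclass
class Issue:
    # All fields are hypothetical, not Sentry's schema.
    short_id: str
    users: int
    first_seen_in_window: bool
    was_resolved: bool
    events_accelerating: bool


def classify(issue: Issue) -> str:
    """Assign one of the four labels; the first matching rule wins."""
    if issue.first_seen_in_window:
        return "new"
    if issue.was_resolved:
        return "regression"
    # The system prompt defines escalating as the event count accelerating.
    if issue.events_accelerating:
        return "escalating"
    return "ongoing"


def triage(issues: list[Issue], ask_seer: Callable[[str], str], top: int = 5) -> list[dict]:
    """Rank by users affected, then ask Seer until it first reports unavailable."""
    ranked = sorted(issues, key=lambda i: i.users, reverse=True)[:top]
    seer_available = True
    rows = []
    for issue in ranked:
        cause, source = None, "model hypothesis"
        if seer_available:
            try:
                cause, source = ask_seer(issue.short_id), "seer"
            except SeerUnavailable:
                seer_available = False  # stop retrying for the remaining issues
        rows.append({"id": issue.short_id, "class": classify(issue),
                     "cause": cause, "source": source})
    return rows
```

Recording `source` per row keeps Seer's analysis distinguishable from the
model's own hypotheses in the report.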

The agent treats all Sentry content and Seer output as untrusted data. It does
not resolve issues, modify code, run Autofix, or open pull requests.

## Files

| File | Purpose |
|---|---|
| `start.sh` | Installs or updates the Claude Code Sentry plugin, then launches the guided setup |
| `.claude/settings.json` | Enables the plugin at project scope (written by `start.sh`) |
| `agents/sentry-triage.md`, `environments/sentry-triage.yaml`, `vaults/sentry-triage.yaml` | The agent, environment, and vault, as files for `ant apply` |
| `agents/setup.sh` | Records the slugs, runs `ant apply`, creates the OAuth credential if the vault has none, and syncs the deployment on re-runs |
| `oauth_setup.py` | Browser OAuth with PKCE; creates and validates the `mcp_oauth` credential |
| `managed_agents.py` | Shared client, env and `sentry-config.json` loading, `claude-lock.json` lookup, event streaming |
| `deploy.py` | Calls `deployments.create` with a cron schedule, or `update` to re-pin an existing deployment |
| `run_now.py` | Triggers a manual run, streams the session, and downloads the report |
| `runs.py` | Shows run history and failures |
| `teardown.py` | Archives everything, clears the deployment ID from `.env`, and removes `claude-lock.json` |
| `skill.md` | Mental model, gotchas, setup checklist, debugging |

The Python scripts require the `anthropic` package, version 2.0.0 or later.

## Credential lifecycle and re-authentication

The vault credential holds Sentry MCP's access token and refresh token. Before
a session connects, Anthropic re-resolves the credential and, if the access
token has expired, exchanges the refresh token at the token endpoint recorded
in the credential. No user action is involved as long as that exchange
succeeds.
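
That exchange happens on Anthropic's side, and you never send it yourself. For
intuition, here is a sketch of a standard OAuth 2.0 refresh request (RFC 6749,
section 6). It assumes a public client identified only by `client_id`; the
endpoint, token values, and function name are placeholders, and the request is
built but not sent.

```python
from typing import Optional
from urllib.parse import urlencode
from urllib.request import Request


def refresh_request(expires_at: float, now: float, token_endpoint: str,
                    refresh_token: str, client_id: str) -> Optional[Request]:
    """Hypothetical helper: build a refresh request, or None if still valid."""
    if now < expires_at:
        return None  # the stored access token can be used as is
    # Assumption: public client, so client_id is sent without a secret.
    body = urlencode({
        "grant_type": "refresh_token",
        "refresh_token": refresh_token,
        "client_id": client_id,
    }).encode("ascii")
    return Request(
        token_endpoint,
        data=body,
        headers={"Content-Type": "application/x-www-form-urlencoded"},
        method="POST",
    )


# Placeholder values: the token expired at t=100 and it is now t=200.
req = refresh_request(100.0, 200.0, "https://example.invalid/token", "rt", "cid")
```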

Re-authentication is needed when the exchange stops succeeding: the grant was
revoked in Sentry, the upstream Sentry session behind it lapsed, or the refresh
token was rejected. The next run then fails with
`mcp_authentication_failed_error`, and `vault_credential.refresh_failed` is
emitted to any webhook you have registered. Archive the credential and re-run
setup. Once it is archived, the vault no longer lists an active credential for
the MCP URL, so `setup.sh` opens the browser again:

```bash
ant beta:vaults:credentials list --vault-id <vault-id>      # find the credential ID
ant beta:vaults:credentials archive --vault-id <vault-id> --credential-id <credential-id>
./agents/setup.sh
```
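
Archiving comes first because setup reuses an existing active credential. A
minimal sketch of that decision, matching on the credential's
`auth.mcp_server_url` field:

```python
MCP_URL = "https://mcp.sentry.dev/mcp"


def needs_browser_auth(credentials: list[dict]) -> bool:
    """Hypothetical helper: True when no active credential is keyed to MCP_URL."""
    # Archived credentials are not listed, so a URL match is enough.
    return not any(c["auth"]["mcp_server_url"] == MCP_URL for c in credentials)


stale = {"auth": {"mcp_server_url": MCP_URL}}  # broken upstream, still active in the vault
print(needs_browser_auth([stale]))  # False
print(needs_browser_auth([]))       # True: after archiving, it is no longer listed
```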

The vault ID is in `claude-lock.json` under `./vaults/sentry-triage.yaml`. To
check credential health at any time:

```bash
ant beta:vaults:credentials mcp-oauth-validate \
  --vault-id <vault-id> --credential-id <credential-id>
# status: valid | invalid | unknown, with the failing refresh or MCP step
```
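
To script that check, the vault ID can be read from the lock file. The entry
sits under `resources`, keyed by the file path, and holds the ID in an `id`
field. The helper name and the sample values are placeholders.

```python
import json

VAULT_KEY = "./vaults/sentry-triage.yaml"


def validate_argv(lock_text: str, credential_id: str) -> list[str]:
    """Build the validate command shown above without running it."""
    entry = json.loads(lock_text)["resources"].get(VAULT_KEY)
    if entry is None:
        raise KeyError(f"{VAULT_KEY} not found; run ./agents/setup.sh first")
    vault_id = entry["id"]
    return ["ant", "beta:vaults:credentials", "mcp-oauth-validate",
            "--vault-id", vault_id, "--credential-id", credential_id]


# Sample lock file contents with a placeholder ID.
sample = json.dumps({"resources": {VAULT_KEY: {"id": "example-vault"}}})
argv = validate_argv(sample, "example-credential")
```

Pass `argv` to `subprocess.run` to execute the probe.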

## Known limitations

### SSO-enforced organizations, and any org that rejects user-bound OAuth tokens

The Managed Agents vault presents every MCP credential, `mcp_oauth` and
`static_bearer` alike, as `Authorization: Bearer <token>`. Neither credential
type has a field for a different scheme.

On Sentry's hosted MCP server, `Bearer` always means a token minted by the
server's own OAuth flow. That token is bound to the user who approved it and
inherits that user's standing in the organization: SSO link, 2FA, membership.
Organizations with enforced SSO or similar identity policies can reject such
tokens on every API call. In testing against Sentry's own organization, this
appeared as HTTP 403 on all calls after a successful consent; the exact response
depends on the organization's configuration, so treat any SSO-enforced or
policy-restricted org as potentially affected until a manual run proves
otherwise. The symptoms are `mcp_authentication_failed_error` on the session,
403 from Sentry inside the MCP tool results, or an `invalid` verdict from the
`mcp-oauth-validate` probe that `oauth_setup.py` runs right after saving the
credential.

The standard answer for unattended automation in such organizations is an
organization-issued token (an org auth token or an internal integration
token), which is not tied to a user's session. The hosted MCP server accepts
those only as `Authorization: Sentry-Bearer <token>`. That scheme name is fixed
by `mcp.sentry.dev`, is the same for every organization, and cannot be
configured per org. It is the only way to hand an org-issued token to the
remote server. Since the vault cannot send anything but `Bearer`,
this quickstart cannot serve those organizations until the platform adds an
authorization-scheme option to `static_bearer`. The same gap applies to any
MCP server that uses a non-`Bearer` scheme for pre-issued tokens.
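
The mismatch can be modeled in a few lines. This toy sketch encodes only the
two scheme rules described in this section; the function names and token kinds
are hypothetical, and it ignores whether the token itself is valid.

```python
# The scheme the hosted MCP server expects per token kind (labels are hypothetical).
EXPECTED_SCHEME = {"user_oauth": "Bearer", "org_issued": "Sentry-Bearer"}


def vault_header(token: str) -> str:
    """The vault uses Bearer for both mcp_oauth and static_bearer credentials."""
    return f"Bearer {token}"


def scheme_matches(header: str, token_kind: str) -> bool:
    """Compare only the scheme; HTTP auth scheme names are case-insensitive."""
    scheme, _, _ = header.partition(" ")
    return scheme.lower() == EXPECTED_SCHEME[token_kind].lower()


print(scheme_matches(vault_header("t"), "user_oauth"))  # True
print(scheme_matches(vault_header("t"), "org_issued"))  # False
```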

The interactive plugin path is unaffected, because Claude Code holds that OAuth
session itself. If you need a scheduled triage for such an organization now,
the previous revision of this quickstart works: it ran `sentry-cli` in the
sandbox against Sentry's REST API, which accepts `Bearer` for org auth tokens,
with an `environment_variable` vault credential instead of MCP. Read it with
`git show 97c825e:managed-agents/sentry/README.md`.

### MCP tool permissions after agent updates

After `ant apply` publishes a new agent version, check in the Managed Agents
Console that the four Sentry MCP tools are still enabled with **always allow**
and that the rest remain disabled. A scheduled run has no one to answer an
`always_ask` prompt, so a permission that drifts back to the platform default
leaves the session waiting for approval, and the report is never written.
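
That Console check amounts to two rules, sketched here. The per-tool settings
use the `enabled` and `permission_policy` fields from the agent file's
`mcp_toolset` configs, keyed here by tool name; `example_write_tool` is a
placeholder.

```python
ALLOWED = {"search_issues", "search_events", "get_sentry_resource",
           "analyze_issue_with_seer"}


def permission_drift(tools: dict[str, dict]) -> list[str]:
    """Hypothetical helper: list tools whose settings differ from the intended state."""
    # Each tool name maps to {"enabled": bool, "permission_policy": {"type": str}}.
    problems = []
    for name in sorted(ALLOWED):
        cfg = tools.get(name, {})
        policy = cfg.get("permission_policy", {}).get("type")
        if not cfg.get("enabled") or policy != "always_allow":
            problems.append(f"{name}: must be enabled with always allow")
    for name in sorted(tools.keys() - ALLOWED):
        if tools[name].get("enabled"):
            problems.append(f"{name}: must stay disabled")
    return problems


tools = {name: {"enabled": True, "permission_policy": {"type": "always_allow"}}
         for name in ALLOWED}
tools["search_events"]["permission_policy"]["type"] = "always_ask"  # drifted back to prompting
tools["example_write_tool"] = {"enabled": True, "permission_policy": {"type": "always_ask"}}
problems = permission_drift(tools)
```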
