# Setup tips & tricks: scheduled Sentry triage with an MCP OAuth vault credential

Things that aren't obvious from the docs and tend to cost debugging time. Use
the setup checklist below when walking someone through the quickstart.

---

## Mental model

### Two Sentry authorizations, on purpose

```
./start.sh
  ├─ installs/updates the Sentry plugin for Claude Code (.claude/settings.json)
  └─ launches this guided setup
       │
       ├─ plugin MCP (Claude Code's own OAuth; /mcp to sign in):
       │    list orgs and projects, confirm the target with the user
       │
       └─ ./agents/setup.sh --org <slug> --project <slug>
            ├─ sentry-config.json: the two non-secret slugs
            ├─ ant apply: agent + environment + vault → claude-lock.json
            └─ oauth_setup.py: browser grant → mcp_oauth credential in the vault
                               → mcp-oauth-validate probe

cron → deployment → session ──(vault injects token)──▶ mcp.sentry.dev
                                                        issues + optional Seer RCA
                                                        └── TRIAGE_REPORT.md
```

Claude Code owns the plugin's credential and does not expose it; the vault owns
the scheduled agent's credential and Anthropic refreshes it. Never inspect or
copy Claude Code's credential files, and never put a Sentry token in `.env`,
the shell environment, or the agent prompt.

### Where the token lives

An `mcp_oauth` credential is keyed by `mcp_server_url`. When a session's agent
declares an `mcp_servers` entry with exactly that URL, Anthropic attaches the
token to the connection outside the sandbox. The container never holds it, so
there is nothing for a prompt injection to read. Two things must match
character for character: the agent's `mcp_servers[].url` and the credential's
`auth.mcp_server_url`, both `https://mcp.sentry.dev/mcp`.
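
A minimal sketch of that exact-match rule, assuming the agent and credentials
are plain dicts shaped like the two field paths above. `unmatched_servers` is a
hypothetical helper, not part of the quickstart.

```python
MCP_URL = "https://mcp.sentry.dev/mcp"


def unmatched_servers(agent: dict, credentials: list[dict]) -> list[str]:
    """Hypothetical helper: declared MCP URLs that no credential matches."""
    # Assumed shapes: credential["auth"]["mcp_server_url"] and
    # agent["mcp_servers"][i]["url"].
    known = {c["auth"]["mcp_server_url"] for c in credentials}
    # Plain string comparison.
    return [s["url"] for s in agent["mcp_servers"] if s["url"] not in known]


creds = [{"auth": {"mcp_server_url": MCP_URL}}]
print(unmatched_servers({"mcp_servers": [{"url": MCP_URL}]}, creds))  # []
print(unmatched_servers({"mcp_servers": [{"url": MCP_URL + "/other"}]}, creds))
# ['https://mcp.sentry.dev/mcp/other']
```

A different path is enough to leave the server without a matching
credential.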

What keeping the token out of the sandbox doesn't give you is a limit on
actions: the agent can still do anything the grant and the enabled tools allow.
Both are read-only here. The grant is what the user approved on Sentry's
consent screen (**Inspect Issues & Events** and **Seer** only), and the
`mcp_toolset` is fail-closed with four tools enabled, so tools Sentry adds
later stay unavailable to the agent.
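
A rough model of how the two limits combine. The four enabled tool names are
the agent's allowlist; `added_later` is a placeholder for a tool Sentry adds to
either skill later.

```python
# Tools covered by the grant (Inspect Issues & Events and Seer).
granted = {
    "search_issues",
    "search_events",
    "get_sentry_resource",
    "analyze_issue_with_seer",
    "added_later",
}


def usable_tools(granted: set, enabled: set) -> list[str]:
    """A tool works only if it is on the allowlist AND the grant covers it."""
    return sorted(tool for tool in granted if tool in enabled)


enabled = {
    "search_issues",
    "search_events",
    "get_sentry_resource",
    "analyze_issue_with_seer",
}
print(usable_tools(granted, enabled))
# ['analyze_issue_with_seer', 'get_sentry_resource', 'search_events', 'search_issues']
```

`added_later` is covered by the grant but still excluded, which is what
fail-closed means here: anything not explicitly enabled is off.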

### A deployment is the whole host process

A **deployment** bundles the agent, environment, vault, and initial user
message with a cron schedule, which starts sessions on Anthropic infrastructure.
Nothing runs on your machine after `deploy.py`.

---

## Gotchas

### The vault always sends `Authorization: Bearer`

Both MCP credential types (`mcp_oauth`, `static_bearer`) present the token as
`Authorization: Bearer <token>`; there is no field for another scheme. On
Sentry's hosted MCP server, `Bearer` means a token from its own OAuth flow,
which is bound to the approving user and inherits that user's standing in the
org. SSO-enforced or otherwise policy-restricted organizations can reject that
token on every call (seen as 403s on Sentry's own org; assume any SSO org may
behave this way until a manual run proves otherwise).

The fix those orgs expect is an org auth token or internal integration token.
The server accepts those only as `Authorization: Sentry-Bearer <token>`, a
fixed scheme of `mcp.sentry.dev` that no org can change and the vault cannot
send. The consent completes and the credential saves even when the org will
reject the token, so `oauth_setup.py` runs `mcp-oauth-validate` right after
creating the credential to surface the rejection early, when the probe can
detect it. There is no in-vault workaround; the README's "Known limitations"
has the details and the `sentry-cli` alternative.
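
A toy model of why both routes fail in such an org. It assumes only the two
rules described above; the token-kind labels, `vault_header`, and `accepted`
are hypothetical and do not reflect Sentry's actual server code.

```python
# Hypothetical labels for the two token kinds, mapped to the scheme each needs.
REQUIRED_SCHEME = {"user_oauth": "Bearer", "org_token": "Sentry-Bearer"}


def vault_header(token: str) -> str:
    """The vault has one scheme, whatever kind of token it stores."""
    return f"Bearer {token}"


def accepted(header: str, kind: str, org_rejects_user_tokens: bool) -> bool:
    """Toy stand-in for the server's decision (assumed, not Sentry's code)."""
    scheme = header.split(" ", 1)[0]
    if scheme != REQUIRED_SCHEME[kind]:
        return False  # token arrived under the wrong scheme
    return not (kind == "user_oauth" and org_rejects_user_tokens)


print(accepted(vault_header("t"), "user_oauth", False))  # True
print(accepted(vault_header("t"), "user_oauth", True))  # False: org policy
print(accepted(vault_header("t"), "org_token", True))  # False: wrong scheme
```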

### `allow_mcp_servers` is separate from `allowed_hosts`

Under `networking.type: limited`, the sandbox's `allowed_hosts` gates what
shell commands can reach, and `allow_mcp_servers: true` is the separate opt-in
for the platform's own connection to declared MCP servers. This environment
keeps `allowed_hosts: []`, so `bash` has no network and Sentry is reachable
only through the MCP tools. Drop `allow_mcp_servers` and the session fails with
`mcp_egress_blocked_error`.
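
A small sketch of the two settings, using the field names above, under
`limited` networking. A bare hostname matches only that exact host, and a
missing `allow_mcp_servers` defaults to false; both helper functions are
hypothetical.

```python
networking = {"type": "limited", "allowed_hosts": [], "allow_mcp_servers": True}


def shell_can_reach(net: dict, host: str) -> bool:
    """Hypothetical: shell egress to a host listed in allowed_hosts (exact match)."""
    return host in net.get("allowed_hosts", [])


def platform_can_reach_mcp(net: dict, host: str) -> bool:
    """Hypothetical: MCP egress needs the opt-in flag (default false) or a listed host."""
    return bool(net.get("allow_mcp_servers", False)) or host in net.get("allowed_hosts", [])


print(shell_can_reach(networking, "mcp.sentry.dev"))  # False
print(platform_can_reach_mcp(networking, "mcp.sentry.dev"))  # True

# With allowed_hosts empty, dropping the flag blocks the MCP server.
no_flag = {"type": "limited", "allowed_hosts": []}
print(platform_can_reach_mcp(no_flag, "mcp.sentry.dev"))  # False
```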

### The credential is created once, and archiving is how you re-authorize

`setup.sh` lists the vault's credentials and skips OAuth if one already
matches the MCP URL. Archived credentials are not listed, so the re-auth path
is: archive, re-run `setup.sh`, approve in the browser. The vault ID is in
`claude-lock.json` under `./vaults/sentry-triage.yaml`:

```bash
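# Find the ID of the credential for the Sentry MCP URL.
ant beta:vaults:credentials list --vault-id <vault-id>
# Archive it so setup no longer sees a match.
ant beta:vaults:credentials archive --vault-id <vault-id> --credential-id <credential-id>
# Re-run setup and approve the new grant in the browser.
./agents/setup.sh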
```

`mcp_server_url`, `token_endpoint`, and `client_id` are immutable on a
credential, which is why replacement rather than update is the path.
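
The skip-or-authorize decision can be sketched as follows. The `archived` flag
and both helpers are hypothetical stand-ins for the vault's listing behavior,
not what `setup.sh` literally runs.

```python
MCP_URL = "https://mcp.sentry.dev/mcp"


def list_credentials(vault: list[dict]) -> list[dict]:
    """Hypothetical stand-in for the list call, which omits archived entries."""
    return [c for c in vault if not c["archived"]]  # "archived" is an assumed field


def needs_oauth(vault: list[dict], url: str) -> bool:
    """Open the browser only when no listed credential matches the URL."""
    return all(c["auth"]["mcp_server_url"] != url for c in list_credentials(vault))


vault = [{"auth": {"mcp_server_url": MCP_URL}, "archived": False}]
print(needs_oauth(vault, MCP_URL))  # False: OAuth is skipped
vault[0]["archived"] = True
print(needs_oauth(vault, MCP_URL))  # True: setup asks for a new grant
```

The check only asks whether a matching credential exists, so a revoked but
unarchived one still causes OAuth to be skipped.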

### The deployment pins an agent version

An agent update writes a new agent version, and sessions you start by hand use
the latest. The deployment doesn't: it keeps the version it pinned at create
time, so a prompt edit alone never reaches scheduled runs. Re-running
`./agents/setup.sh` does both halves: `ant apply` publishes the change, then
`deploy.py` (which setup runs when `.env` has a deployment ID) calls
`deployments.update` to re-pin to the latest (passing the bare agent ID means
"latest version"). The same call re-sends the environment ID, `vault_ids`, and
the initial user message, because the deployment otherwise keeps the values it
was created with. That matters after you recreate a vault or environment, or
change the org or project in `sentry-config.json`.
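
A minimal in-memory model of the pinning behavior. The classes, their fields,
and the IDs are hypothetical and make no SDK calls; the point is that
publishing and re-pinning are separate steps.

```python
from dataclasses import dataclass


@dataclass
class Agent:
    """Hypothetical model of an agent; each update bumps the version."""

    latest_version: int = 1

    def publish(self) -> None:
        self.latest_version += 1  # the `ant apply` half


@dataclass
class Deployment:
    """Hypothetical model of a deployment; holds copies taken at create time."""

    pinned_version: int
    vault_ids: list[str]

    def repin(self, agent: Agent, vault_ids: list[str]) -> None:
        # The `deployments.update` half: resolve "latest" now and re-send IDs.
        self.pinned_version = agent.latest_version
        self.vault_ids = list(vault_ids)


agent = Agent()
deployment = Deployment(agent.latest_version, ["vault-old"])
agent.publish()
print(agent.latest_version, deployment.pinned_version)  # 2 1
deployment.repin(agent, ["vault-new"])
print(deployment.pinned_version, deployment.vault_ids)  # 2 ['vault-new']
```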

### Cron is wall-clock, with DST edges

`0 9 * * 1-5` in `America/New_York` fires at 9:00 AM Eastern regardless of
DST. Times that don't exist on spring-forward day are skipped, and times that
occur twice on fall-back day fire twice. If that matters, schedule outside 1-3
AM local or use UTC. Runs may start up to 10 seconds late, granularity is
per-minute, and an org can have up to 1,000 deployments.
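
To check whether a given local time lands on a DST edge, a sketch like this
counts how many real instants it maps to. It uses the standard `zoneinfo`
module and assumes a system time zone database is available; `firings` is a
hypothetical helper, not the scheduler's code.

```python
from datetime import datetime, timezone
from zoneinfo import ZoneInfo


def firings(wall: datetime, tz_name: str) -> list[datetime]:
    """Hypothetical helper: UTC instants at which a naive local time occurs."""
    tz = ZoneInfo(tz_name)
    instants = set()
    for fold in (0, 1):  # fold selects the first or second reading of a repeated hour
        utc = wall.replace(tzinfo=tz, fold=fold).astimezone(timezone.utc)
        # A nonexistent local time does not survive the round trip.
        if utc.astimezone(tz).replace(tzinfo=None) == wall:
            instants.add(utc)
    return sorted(instants)


NY = "America/New_York"
print(len(firings(datetime(2025, 3, 9, 2, 30), NY)))  # 0: skipped
print(len(firings(datetime(2025, 11, 2, 1, 30), NY)))  # 2: fires twice
print(len(firings(datetime(2025, 3, 10, 9, 0), NY)))  # 1
```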

After `deployments.create`, check `schedule.upcoming_runs_at` in the response
to confirm the expression fires when you expect (`deploy.py` prints it).

### Permanent failures auto-pause the deployment

`vault_not_found_error`, `vault_archived_error`, `agent_archived_error`, and
`environment_archived_error` pause the deployment and set `paused_reason`, so a
misconfigured deployment doesn't keep failing on schedule indefinitely.
Transient failures (rate limits, backend errors) don't pause it. `runs.py`
lists both kinds: every trigger writes a deployment run record, and the record
carries `error.type` when no session was produced.
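
One way to sort run records into those buckets, assuming each record is a dict
with an optional `error.type`. `classify_run` is hypothetical, and the set holds
only the error types this guide names, so it may be incomplete.

```python
# Error types this guide says pause the deployment (possibly not exhaustive).
PERMANENT = {
    "vault_not_found_error",
    "vault_archived_error",
    "agent_archived_error",
    "environment_archived_error",
}


def classify_run(run: dict) -> str:
    """Hypothetical helper; assumes run["error"]["type"] is set only on failure."""
    error = run.get("error")
    if not error:
        return "ok"
    return "permanent" if error["type"] in PERMANENT else "transient"


print(classify_run({}))  # ok
print(classify_run({"error": {"type": "agent_archived_error"}}))  # permanent
# "some_backend_error" is a made-up type standing in for anything unlisted.
print(classify_run({"error": {"type": "some_backend_error"}}))  # transient
```

For an unfamiliar error type, `paused_reason` on the deployment is the better
signal than a local list.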

### `pause` is not `archive`

`pause` stops future scheduled triggers. In-flight sessions keep running, and
manual runs still work while paused. `unpause` resumes from the next occurrence
(missed runs are not backfilled). `archive` is terminal.
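
The same rules as a small state machine. The class is hypothetical; `status`
is `active` or `paused`, and an archived deployment reports `active` with
`archived_at` set.

```python
from datetime import datetime, timezone


class DeploymentState:
    """Hypothetical model of pause, unpause, and archive."""

    def __init__(self) -> None:
        self.status = "active"
        self.archived_at = None

    def _move_to(self, status: str) -> None:
        if self.archived_at is not None:
            raise RuntimeError("archive is terminal")
        self.status = status

    def pause(self) -> None:
        self._move_to("paused")  # manual runs still work while paused

    def unpause(self) -> None:
        self._move_to("active")  # missed runs are not backfilled

    def archive(self) -> None:
        self._move_to("active")
        self.archived_at = datetime.now(timezone.utc).isoformat()

    def fires_on_schedule(self) -> bool:
        if self.archived_at is not None:
            return False  # the schedule stops
        return self.status == "active"


state = DeploymentState()
state.pause()
print(state.status, state.fires_on_schedule())  # paused False
```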

### Report files lag the session by a few seconds

The agent writes to `/mnt/session/outputs/`, which the Files API captures
automatically. Indexing can lag 1-3 seconds after the session goes idle, so
`run_now.py` retries the empty list a few times before giving up.
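
A minimal sketch of that retry. `list_files` stands in for the Files API call,
and the attempt count and delay are assumptions, not the values `run_now.py`
uses.

```python
import time
from collections.abc import Callable


def wait_for_files(
    list_files: Callable[[], list],  # hypothetical stand-in for the Files API call
    attempts: int = 5,  # assumed value
    delay: float = 1.0,  # assumed value, in seconds
) -> list:
    """Poll until the listing is non-empty; return [] after the last attempt."""
    for attempt in range(attempts):
        files = list_files()
        if files:
            return files
        if attempt < attempts - 1:  # no sleep after the final try
            time.sleep(delay)
    return []


responses = iter([[], [], ["TRIAGE_REPORT.md"]])
print(wait_for_files(lambda: next(responses), delay=0))  # ['TRIAGE_REPORT.md']
```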

### Seer unavailable is not an auth failure

Seer may be unavailable because the organization has not enabled it, the plan
does not include it, repository/code mappings are absent, or the issue category
is not supported. The agent tries once per run, then labels the remaining
analyses **Model hypothesis** instead of retrying. A Seer result is
evidence-backed advice, not
permission to run Autofix or open a pull request.
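
One reading of that policy, sketched in code: the first "unavailable" answer
turns Seer off for the rest of the run. `ask_seer`, `SeerUnavailable`, and the
issue IDs are hypothetical; the agent follows its prompt, not a script like
this.

```python
from collections.abc import Callable


class SeerUnavailable(Exception):
    """Hypothetical signal for "not enabled, not in plan, or unsupported"."""


def label_issues(issue_ids: list[str], ask_seer: Callable[[str], str]) -> dict:
    """Stop calling Seer after its first unavailable response."""
    labels = {}
    seer_available = True
    for issue_id in issue_ids:
        if seer_available:
            try:
                ask_seer(issue_id)
                labels[issue_id] = "Seer RCA"
                continue
            except SeerUnavailable:
                seer_available = False  # no retries for the rest of the run
        labels[issue_id] = "Model hypothesis"
    return labels


def always_unavailable(issue_id: str) -> str:
    raise SeerUnavailable(issue_id)


print(label_issues(["A-1", "A-2"], always_unavailable))
# {'A-1': 'Model hypothesis', 'A-2': 'Model hypothesis'}
```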

---

## Setup checklist

1. Confirm `uv`, `ant` 2.0+, `jq`, and Claude Code are installed. Sign in
   once with [`ant auth login`](https://platform.claude.com/docs/en/cli-sdks-libraries/cli/quickstart)
   or put only `ANTHROPIC_API_KEY` in `.env`. The `ant` CLI and the SDK share
   the login.
2. Use the Sentry plugin's MCP tools to list the organizations and projects the
   user can access. If the plugin's `sentry` server is not authenticated, ask
   the user to run `/mcp` and sign in. Ask them to choose the target; do not
   infer a production project.
3. `uv sync`.
4. `./agents/setup.sh --org <organization-slug> --project <project-slug>` →
   writes `sentry-config.json`, `ant apply` creates the agent, environment, and
   vault and writes `claude-lock.json`, then `oauth_setup.py` opens the
   browser. Explain the second consent before it opens and stop while the user
   completes it. Read back the `credential: validation status` line; `invalid`
   means the limitation described under "The vault always sends
   `Authorization: Bearer`".
5. `uv run python deploy.py` → reads the three IDs from `claude-lock.json`,
   creates the deployment, appends `CLAUDE_DEPLOYMENT_ID` to `.env`. Check the
   printed upcoming runs.
6. `uv run python run_now.py` → streams a manual run and downloads
   `TRIAGE_REPORT.md` to `reports/<session_id>/`. Watch for `session.error`,
   especially `mcp_authentication_failed_error`.
7. Verify the report: searches are constrained to the selected org and project,
   top issues are ranked by users affected, Seer status is explicit, each top
   issue labels either **Seer RCA** or **Model hypothesis**, and no issue state,
   code, or pull request was changed.
8. Ask before leaving the cron deployment active. `uv run python runs.py` shows
   history.
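
The mechanical parts of step 7 could be checked with something like the sketch
below, assuming the report's top issues have already been copied into dicts.
The field names, sample data, and `report_problems` are hypothetical, and the
"nothing was changed" check still needs a human.

```python
LABELS = {"Seer RCA", "Model hypothesis"}


def report_problems(issues: list[dict], project: str) -> list[str]:
    """Hypothetical check; assumes keys id, project, users_affected, label."""
    problems = []
    users = [issue["users_affected"] for issue in issues]
    if users != sorted(users, reverse=True):
        problems.append("not ranked by users affected")
    for issue in issues:
        if issue["project"] != project:
            problems.append(f"{issue['id']}: outside the selected project")
        if issue["label"] not in LABELS:
            problems.append(f"{issue['id']}: missing analysis label")
    return problems


sample = [  # made-up data
    {"id": "A-1", "project": "web", "users_affected": 40, "label": "Seer RCA"},
    {"id": "A-2", "project": "web", "users_affected": 7, "label": ""},
]
print(report_problems(sample, "web"))  # ['A-2: missing analysis label']
```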

To change the prompt or model later, edit `agents/sentry-triage.md` and re-run
`./agents/setup.sh`. It publishes the change and re-pins the deployment (see
"The deployment pins an agent version" above).

To stop: `uv run python teardown.py` archives the deployment and everything in
`claude-lock.json` (the vault's credential goes with it), then removes the
deployment ID from `.env` and deletes the lockfile. After a teardown,
`./agents/setup.sh` and `deploy.py` start from scratch. If teardown fails
partway, fix the cause and run it again. To leave the schedule running, skip
teardown.
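
A sketch of an ordering that makes such a re-run safe: archive remote resources
first and touch local state last. `archive`, `AlreadyArchived`, and the IDs are
hypothetical, and this is not the code in `teardown.py`.

```python
from collections.abc import Callable


class AlreadyArchived(Exception):
    """Hypothetical signal that an earlier attempt handled this resource."""


def teardown(resource_ids: list[str], archive: Callable[[str], None], env: str) -> str:
    """Archive everything, then return .env text without the deployment ID."""
    for resource_id in resource_ids:
        try:
            archive(resource_id)
        except AlreadyArchived:
            pass  # tolerated so a second run can get past finished work
    # Reached only if no other error escaped, so a failure keeps the IDs around.
    lines = env.splitlines(keepends=True)
    return "".join(x for x in lines if not x.startswith("CLAUDE_DEPLOYMENT_ID="))


archived: list[str] = []
env_text = "OTHER=1\nCLAUDE_DEPLOYMENT_ID=dep-1\n"
print(repr(teardown(["dep-1", "vault-1"], archived.append, env_text)))  # 'OTHER=1\n'
```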

## Debugging a failed run

| Symptom | Likely cause |
|---|---|
| `mcp_authentication_failed_error` on the first run, or `mcp-oauth-validate` says `invalid` right after setup | The organization rejects the user-bound MCP OAuth token (SSO enforcement or a similar policy). The org-issued token it would accept needs `Sentry-Bearer`, which the vault cannot send. See the README's "Known limitations" |
| `mcp_authentication_failed_error` after runs that used to work | Refresh failed: grant revoked or upstream session lapsed. `mcp-oauth-validate` shows the failing step. Archive the credential and re-run `./agents/setup.sh` |
| `mcp_egress_blocked_error` | `allow_mcp_servers: true` missing from the environment's `networking`. Restore it and re-run setup |
| Session runs but never calls a Sentry tool | `mcp_toolset` missing or its `mcp_server_name` does not match the `mcp_servers` entry, or the tools were disabled in the Console after an agent update |
| Session parks waiting for a confirmation | A tool's `permission_policy` is `always_ask`. Scheduled runs have no one to answer; set it back to `always_allow` and re-pin |
| 403 from Sentry inside a tool result | The grant lacks the skill (approve **Inspect Issues & Events** and **Seer**), or the organization rejects user-bound OAuth tokens (see the first row) |
| `runs.py` shows `vault_not_found_error` or `vault_archived_error` | Vault deleted or archived while the deployment still references it. `ant apply` notices too and refuses to guess: run `ant apply --force --yes vaults` to create a replacement, then `./agents/setup.sh`, which adds the credential to the new vault and points the deployment's `vault_ids` at it. The failure paused the deployment, so finish with `ant beta:deployments unpause --deployment-id $CLAUDE_DEPLOYMENT_ID` (the ID is in `.env`) |
| `ant apply` prints `refusing to apply` | A resource in `claude-lock.json` was changed, archived, or deleted in the Console. The plan says which and why. `--force` overwrites the edit or creates a replacement |
| Scheduled time passed, no run record | Deployment paused (check `paused_reason`), or you're checking within the up-to-10-second start delay |
| `run_now.py` finds no files | Report indexing lag. The script retries, but if it still comes up empty, check the streamed transcript for whether the agent wrote the file |
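
The "never calls a Sentry tool" and "parks waiting for a confirmation" rows are
config mistakes that a pre-flight check could catch. This sketch uses a
simplified agent dict with the keys from `agents/sentry-triage.md`;
`lint_agent` is hypothetical.

```python
def lint_agent(agent: dict) -> list[str]:
    """Hypothetical pre-flight check over a simplified agent definition."""
    servers = {s["name"] for s in agent.get("mcp_servers", [])}
    toolsets = [t for t in agent.get("tools", []) if t.get("type") == "mcp_toolset"]
    problems = [] if toolsets else ["mcp_toolset missing"]
    for toolset in toolsets:
        server = toolset["mcp_server_name"]
        if server not in servers:
            problems.append(f"{server}: no matching mcp_servers entry")
        # Each "configs" entry names a tool and can set its permission_policy.
        for config in toolset.get("configs", []):
            policy = config.get("permission_policy", {}).get("type")
            if policy == "always_ask":
                problems.append(f"{config['name']}: always_ask blocks scheduled runs")
    return problems


agent = {
    "mcp_servers": [
        {"type": "url", "name": "sentry", "url": "https://mcp.sentry.dev/mcp"}
    ],
    "tools": [
        {
            "type": "mcp_toolset",
            "mcp_server_name": "sentry",
            "configs": [
                {"name": "search_issues", "permission_policy": {"type": "always_ask"}}
            ],
        }
    ],
}
print(lint_agent(agent))  # ['search_issues: always_ask blocks scheduled runs']
```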

---

## Production notes

- Keep the grant read-only. A prompt injection in an issue title can at worst
  read what the on-call engineer could; with **Triage Issues** approved it
  could resolve or reassign issues.
- The report lands in the session's files, not your inbox. For delivery,
  register a `session.status_idled` webhook, download the report, and post it
  to Slack (the [`../slack`](../slack) quickstart has the webhook pattern).
  Subscribe to `vault_credential.refresh_failed` on the same webhook to hear
  about a lapsed grant before the next morning's run fails.
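
A bare sketch of routing those two events from one webhook. Only the event
names come from this guide; `handle_event`, its callbacks, and the IDs are
hypothetical, and payload parsing and sender verification are left out.

```python
from collections.abc import Callable


def handle_event(
    event_type: str,
    resource_id: str,  # assumed: already extracted from a verified payload
    download_report: Callable[[str], str],  # hypothetical callback
    post_to_slack: Callable[[str], None],  # hypothetical callback
) -> bool:
    """Route the two subscribed events; return False for anything else."""
    if event_type == "session.status_idled":
        post_to_slack(download_report(resource_id))
        return True
    if event_type == "vault_credential.refresh_failed":
        post_to_slack(f"Sentry credential {resource_id} failed to refresh")
        return True
    return False


posted: list[str] = []
handle_event("session.status_idled", "s-1", lambda sid: f"report {sid}", posted.append)
print(posted)  # ['report s-1']
```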
